# Evals

This directory contains evaluation rubrics for benchmarking the quality of K-12 classroom materials, whether generated by the skills published in this repository or by similar tools. The rubrics were developed jointly by **Learning Commons** and **Anthropic** as part of a shared commitment to transparent, field-grounded quality standards for AI in K-12 education.

The goal is AI-generated instructional materials that are explainable and traceable to authoritative sources: every output should trace back to validated academic standards, learning science research, and high-quality instructional materials, not an approximation of them.

Each rubric criterion targets a specific aspect of an LLM-generated classroom artifact. The criteria are designed for use in LLM-as-judge prompts, though they can also be applied by human evaluators or adapted for deterministic scoring. We publish them openly so that other developers, researchers, and AI-in-education practitioners can inspect our standards, reuse them, and help improve them. This is a living framework: the criteria are grounded in extensive literature review and expert input, and we intend to revise them as the field learns more and as we receive feedback.

---

## Evals contents

| Rubric | Description |
| :---- | :---- |
| `k12-lesson-plan-creation/rubrics/` | Rubrics for scoring lesson-plan outputs: `shared.csv` (core criteria for all lessons) plus subject-specific `math.csv`, `ela.csv`, `science.csv`, and `social_studies.csv` |
| `k12-lesson-differentiation/rubrics/` | Rubrics for scoring differentiation outputs: `differentiation.csv` (tiered differentiation criteria) and `clarifying_question.csv` (scorer for model clarification behavior) |
| `k12-lesson-prep/rubrics/` | Rubric for scoring lesson-prep outputs: `internalization.csv` (the prep conversation and the teacher-only prep note) |
| `k12-check-for-understanding/rubrics/` | Rubric for scoring check-for-understanding outputs: `math.csv` (item quality, misconception-based distractors, and the teacher guide) |

---

## How to use these rubrics

Each rubric is a CSV with the following fields:

| Field | Description |
| ----- | ----- |
| `ID` | Unique criterion identifier (e.g., `P1`, `R3`) |
| `Bucket` | Top-level category: `P` (Pedagogy), `R` (Rigor), `O` (Output/Formatting), or `M` (Model Scaffolding) |
| `Criterion` | Short name for the criterion |
| `What pass requires` | The specific, scoreable condition that constitutes a pass |
| `Notes` | Rationale or design notes |
| `Conditional` | If non-empty, the criterion applies only when this condition is met (e.g., `K-5`, `ELA-Gr8+`) |

For lesson plan generation, apply `shared.csv` first, then layer in the relevant subject-specific file, whose criteria extend the shared set. For a 7th-grade ELA lesson, for example, you'd score against `shared.csv` + `ela.csv`.
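
A minimal sketch of that layering, assuming you run it from this directory and that IDs stay unique across the shared and subject files. The helper names `load_rubric` and `lesson_plan_rubric` are hypothetical, not part of this repo.

```python
import csv
from pathlib import Path


def load_rubric(*paths):
    """Hypothetical helper: read rubric CSVs in order into one list of criteria."""
    criteria, seen_ids = [], set()
    for path in paths:
        # utf-8-sig also accepts files saved with a byte-order mark.
        with open(path, newline="", encoding="utf-8-sig") as f:
            for row in csv.DictReader(f):
                # Assumption: IDs are unique across the combined files.
                if row["ID"] in seen_ids:
                    raise ValueError(f"duplicate criterion ID: {row['ID']}")
                seen_ids.add(row["ID"])
                criteria.append(row)
    return criteria


def lesson_plan_rubric(subject, root="k12-lesson-plan-creation/rubrics"):
    """Hypothetical helper: shared criteria first, then the subject file."""
    root = Path(root)
    return load_rubric(root / "shared.csv", root / f"{subject}.csv")
```

For the ELA case, `lesson_plan_rubric("ela")` returns the shared rows followed by the ELA rows. The duplicate check is there because scores are usually keyed by `ID`, so a collision would silently overwrite a result.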

Conditional criteria (marked in the `Conditional` column) apply only when the specified condition is met. For example, a criterion requiring number talk structures in the style of Cognitively Guided Instruction (CGI) applies to K-5 math only; a criterion requiring a range of sources applies to social studies but not ELA. If the condition isn't met, the criterion is skipped (not failed).
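
One way to sketch the skip rule, assuming you tag each lesson with the set of condition labels it satisfies and that those labels match the `Conditional` values exactly. The function name and the sample rows are hypothetical.

```python
def split_by_condition(criteria, met_conditions):
    """Hypothetical helper: separate criteria to score from criteria to skip."""
    applicable, skipped = [], []
    for criterion in criteria:
        condition = (criterion.get("Conditional") or "").strip()
        # An empty condition means the criterion always applies.
        # Assumption: a condition is met only on an exact label match.
        if not condition or condition in met_conditions:
            applicable.append(criterion)
        else:
            skipped.append(criterion)
    return applicable, skipped


# Hypothetical rows; the ID/condition pairings are made up for illustration.
rows = [
    {"ID": "P1", "Conditional": ""},
    {"ID": "P2", "Conditional": "K-5"},
    {"ID": "R1", "Conditional": "ELA-Gr8+"},
]
applicable, skipped = split_by_condition(rows, {"K-5"})
print([c["ID"] for c in applicable])  # ['P1', 'P2']
print([c["ID"] for c in skipped])     # ['R1']
```

Filtering before judging keeps skipped criteria out of the judge's input, so they can't be recorded as failures by mistake.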

Criteria are scored independently: a failing `R2` tells you something specific about cognitive demand, not just that the output is "bad." Consider tracking per-criterion pass rates across a prompt suite rather than relying on aggregate scores, since an aggregate pass rate can mask a criterion that fails consistently.
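
A small sketch of per-criterion tracking, assuming each run is stored as a mapping from criterion ID to `1`, `0`, or `None` for skipped. The `pass_rates` helper and the scores are made up for illustration.

```python
from collections import defaultdict


def pass_rates(runs):
    """Hypothetical helper: pass rate per criterion ID across a prompt suite."""
    scores = defaultdict(list)
    for run in runs:
        for criterion_id, score in run.items():
            # Assumption: None marks a skipped criterion, which is not counted.
            if score is not None:
                scores[criterion_id].append(score)
    return {cid: sum(values) / len(values) for cid, values in scores.items()}


# Made-up scores for two generated lessons.
runs = [
    {"P1": 1, "P2": 1, "R2": 0, "O1": 1},
    {"P1": 1, "P2": None, "R2": 0, "O1": 1},
]
print(pass_rates(runs))  # {'P1': 1.0, 'P2': 1.0, 'R2': 0.0, 'O1': 1.0}
```

In this made-up suite the aggregate is 5 passes out of 7 scored criteria (about 71%), which hides the fact that `R2` never passes.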

### Running with an LLM judge

You can feed the rubrics into an existing eval harness, or set up scoring manually:

1. Start with a set of lesson materials (you can use the skills in this repo to generate a new set).
2. Pass the lesson materials and the associated rubric CSVs to an LLM, along with an LLM-as-judge prompt instructing it to score the materials as pass (`1`) or fail (`0`) against each rubric criterion.
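
Step 2 could be assembled as in the sketch here. It assumes the documents are already plain text and inlines them in a single message; if your model API supports file attachments, you may prefer those. The function name, section headings, and JSON keys are hypothetical.

```python
import json


def build_judge_input(documents, chat_response, criteria):
    """Hypothetical helper: combine materials, chat response, and rubric."""
    # Assumption: the judge only needs these four columns from each CSV row.
    rubric = [
        {
            "id": c["ID"],
            "bucket": c["Bucket"],
            "criterion": c["Criterion"],
            "pass_requires": c["What pass requires"],
        }
        for c in criteria
    ]
    # Assumption: `documents` maps a file name to its extracted text.
    parts = [f"## Document: {name}\n{text}" for name, text in documents.items()]
    parts.append(f"## Chat response\n{chat_response}")
    parts.append("## Rubric\n" + json.dumps(rubric, indent=2))
    return "\n\n".join(parts)
```

Keeping the documents and the chat response in separate sections lets the judge tell which text came from which source.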

You can use this system prompt to set up your LLM judge:

```
You are a rigorous educational content evaluator. Your job is to assess whether
AI-generated lesson plan documents meet specific rubric criteria.

You will receive:
  1. The lesson-plan documents as attached files.
  2. The model's final chat response (the text it sent back to the user).
  3. A rubric with criteria to judge against.

Grading rules:
  - Judge criteria in the `M` (Model Scaffolding) bucket against the chat
    response. Judge all other criteria against the attached documents — the
    content must actually be present in the documents, not merely claimed in
    the chat response.
  - Pass means the criterion is clearly and fully met. Fail means it is absent,
    incomplete, or only partially met.

Respond ONLY with a valid JSON array — no preamble, no markdown fences, no
trailing text. Each element: {"id": "...", "pass": true|false,
"explanation": "one sentence"}.
```
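
This prompt asks for `true`/`false` verdicts. A minimal sketch for validating that reply and converting it to `1`/`0` scores, assuming you want to reject any reply that doesn't cover exactly the criteria you sent. The `parse_verdicts` helper and the sample reply are hypothetical.

```python
import json


def parse_verdicts(raw_reply, expected_ids):
    """Hypothetical helper: turn the judge's JSON array into {id: 0 or 1}."""
    verdicts = json.loads(raw_reply)  # raises if the reply is not valid JSON
    if not isinstance(verdicts, list):
        raise ValueError("expected a JSON array")

    scores = {}
    for verdict in verdicts:
        # Reject strings like "false", which Python would treat as truthy.
        if not isinstance(verdict.get("pass"), bool):
            raise ValueError(f"non-boolean pass value: {verdict!r}")
        scores[verdict["id"]] = int(verdict["pass"])

    # Assumption: every expected criterion must be judged exactly once.
    if len(scores) != len(verdicts) or set(scores) != set(expected_ids):
        raise ValueError("verdicts do not match the rubric criteria")
    return scores


# Made-up judge reply in the format the prompt requests.
reply = (
    '[{"id": "P1", "pass": true, "explanation": "Standard is cited."},'
    ' {"id": "R3", "pass": false, "explanation": "No open-ended prompt."}]'
)
print(parse_verdicts(reply, ["P1", "R3"]))  # {'P1': 1, 'R3': 0}
```

Raising on a malformed reply lets you retry the call instead of recording a missing criterion as a failure.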

You may also want to create a separate LLM judge for each rubric criterion, each with a prompt that gives more detailed instructions for that criterion.
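
A sketch of one way to generate such prompts from rubric rows, assuming `Bucket` values begin with the bucket letter. The wording, the `criterion_prompt` name, and the `extra_guidance` parameter are hypothetical starting points to adapt.

```python
def criterion_prompt(criterion, extra_guidance=""):
    """Hypothetical helper: system prompt for judging a single criterion."""
    # M criteria are judged on the chat response, all others on the documents.
    # Assumption: the Bucket value starts with its letter (P, R, O, or M).
    is_scaffolding = criterion["Bucket"].strip().startswith("M")
    target = "chat response" if is_scaffolding else "attached documents"

    lines = [
        "You are a rigorous educational content evaluator.",
        f"Judge only criterion {criterion['ID']}: {criterion['Criterion']}.",
        f"Judge it against the {target}.",
        f"Pass requires: {criterion['What pass requires']}",
    ]
    # Optional, criterion-specific detail such as passing and failing examples.
    if extra_guidance:
        lines.append(f"Additional guidance: {extra_guidance}")
    lines.append(
        'Respond ONLY with JSON: {"id": "...", "pass": true|false, '
        '"explanation": "one sentence"}.'
    )
    return "\n".join(lines)
```

This costs one call per criterion, but each prompt can be tuned without affecting how the other criteria are judged.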

Over time, an important aspect of using these criteria effectively is calibrating the judging by modifying the `What pass requires`  or tuning the prompt for your LLM judges. We suggest a simple loop of partnering with education practitioners or researchers.
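
One possible starting point for calibration, assuming experts score a sample of the same materials as the judge. The sketch tallies plain agreement per criterion and the direction of each disagreement; the function name, outcome labels, and scores are hypothetical.

```python
from collections import Counter, defaultdict


def compare_to_experts(judge_scores, expert_scores):
    """Hypothetical helper: per-criterion agreement tallies.

    Assumption: both inputs map (artifact, criterion ID) to 0 or 1.
    """
    tallies = defaultdict(Counter)
    # Only compare items that both the judge and the experts scored.
    for key in sorted(judge_scores.keys() & expert_scores.keys()):
        _, criterion_id = key
        if judge_scores[key] == expert_scores[key]:
            outcome = "agree"
        elif judge_scores[key] == 1:
            outcome = "too_lenient"  # judge passed, experts failed
        else:
            outcome = "too_strict"  # judge failed, experts passed
        tallies[criterion_id][outcome] += 1
    return tallies


# Made-up scores for two lessons.
judge = {("a", "P1"): 1, ("b", "P1"): 0, ("a", "R2"): 1, ("b", "R2"): 1}
expert = {("a", "P1"): 1, ("b", "P1"): 0, ("a", "R2"): 0, ("b", "R2"): 0}
tallies = compare_to_experts(judge, expert)
print(tallies["P1"]["agree"], tallies["R2"]["too_lenient"])  # 2 2
```

A criterion that skews lenient or strict is a candidate for tighter `What pass requires` wording.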

---

## The P/R/O/M framework

All criteria fall into one of four buckets. The buckets reflect two paired goals: **quality** (does the output reflect strong pedagogy and appropriate rigor?) and **usability** (is the output formatted and scaffolded so that a real teacher can actually use it?).

### P — Pedagogy

Pedagogy criteria evaluate whether the output reflects sound instructional design: standards alignment, prerequisite and forward connections, appropriate instructional model, discourse structures, attention to student struggle, and visual/representational choices. These are the criteria most directly grounded in curriculum research and learning science.

Key pedagogical commitments threaded through the P criteria:

* **Curriculum coherence.** Skills should help teachers work within their adopted curriculum. When a teacher uses a high-quality instructional material (HQIM), outputs should be coherent with that curriculum's design logic.
* **Discipline-specific instructional models.** The rubrics branch by subject. Math rubrics measure full standards coverage and student discourse. ELA rubrics are grounded in the science of reading and flag unsupported practices that should be removed from lessons. Science rubrics require inquiry, writing, and quantitative reasoning. Social studies rubrics focus on sourcing and argumentation.
* **Anticipating struggle.** P criteria require more than naming "misconceptions" (a term that implies incorrect beliefs). They require attention to *points of difficulty* more broadly: the patterns, why they arise, and teacher moves for each. Generic "some students may struggle" language fails.

### R — Rigor

Rigor criteria evaluate whether the output maintains grade-level cognitive demand. R criteria are designed to catch any downward drift in the intellectual work students are asked to do.

Three specific checks:

* **Grade-level access for all students.** No materials simplify below the standard's cognitive demand without a scaffold that preserves the core challenge. Access supports are additive, not reductive. This applies across tiers in differentiated materials: below-level materials cover the full standard, including its hardest cases, with scaffolding rather than a simplified version of the task.
* **Critical thinking demanded.** At least one task or prompt must require students to explain reasoning, evaluate a strategy, or connect representations, not just produce a correct answer.  
* **Student agency.** Student-facing materials must include at least one open-ended or reflective prompt, not only guided or structured practice.

### O — Output/Formatting

Output criteria evaluate the artifact itself: correct file structure, appropriate length, teacher- vs. student-facing separation, universal design features, and teacher rationale notes. These exist because a pedagogically strong lesson plan that is too long, confusingly formatted, or missing student materials has limited real-world utility.

One criterion worth calling out: **designed for teacher adaptation.** Teacher-facing outputs should explicitly note which elements are non-negotiable (curriculum sequence, grade-level demand, discourse structure) and why, so teachers who want to adapt the materials have a principled basis for deciding what to preserve.

### M — Model Scaffolding

Model Scaffolding criteria evaluate the model's conversational behavior, not the artifact content: whether it asks for missing information before generating, whether it proactively produces student-facing materials without re-prompting, and whether it offers meaningful follow-up options at the close of Turn 1.

---

## Data dependency

These skills depend on Learning Commons' Knowledge Graph (KG), a curated, structured dataset of academic standards, learning progressions, misconceptions, and high-quality instructional materials. Rubric criteria that reference specific KG-sourced content (e.g., standard progressions, IM misconceptions, learning components) require KG access to score real model outputs accurately. To get set up with the Learning Commons MCP, see the [Learning Commons website](https://learningcommons.org).
